---
name: architecture
description: Create or evaluate an architecture decision record (ADR). Use when choosing between technologies (e.g., Kafka vs SQS), documenting a design decision with trade-offs and consequences, reviewing a system design proposal, or designing a new component from requirements and constraints.
argument-hint: "<decision or system to design>"
---

# /architecture

> If you see unfamiliar placeholders or need to check which tools are connected, see [CONNECTORS.md](../../CONNECTORS.md).

Create an Architecture Decision Record (ADR), evaluate a system design, or design a new component from requirements and constraints.

## Usage

```
/architecture $ARGUMENTS
```

## Modes

- **Create an ADR**: "Should we use Kafka or SQS for our event bus?"
- **Evaluate a design**: "Review this microservices proposal"
- **System design**: "Design the notification system for our app"

See the **system-design** skill for detailed frameworks on requirements gathering, scalability analysis, and trade-off evaluation.

## Output — ADR Format

```markdown
# ADR-[number]: [Title]

**Status:** Proposed | Accepted | Deprecated | Superseded
**Date:** [Date]
**Deciders:** [Who needs to sign off]

## Context
[What is the situation? What forces are at play?]

## Decision
[What is the change we're proposing?]

## Options Considered

### Option A: [Name]
| Dimension | Assessment |
|-----------|------------|
| Complexity | [Low/Med/High] |
| Cost | [Assessment] |
| Scalability | [Assessment] |
| Team familiarity | [Assessment] |

**Pros:** [List]
**Cons:** [List]

### Option B: [Name]
[Same format]

## Trade-off Analysis
[Key trade-offs between options with clear reasoning]

## Consequences
- [What becomes easier]
- [What becomes harder]
- [What we'll need to revisit]

## Action Items
1. [ ] [Implementation step]
2. [ ] [Follow-up]
```
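A draft can be checked against this format mechanically before it goes to the deciders. Here is a minimal sketch, assuming numeric ADR ids, single-letter option labels, exactly one status value, and at least two options. The helper `check_adr`, its messages, and the sample draft are hypothetical and not part of this skill.

```python
import re

# Section headings and status values copied from the ADR format.
REQUIRED_SECTIONS = [
    "Context",
    "Decision",
    "Options Considered",
    "Trade-off Analysis",
    "Consequences",
    "Action Items",
]
STATUSES = {"Proposed", "Accepted", "Deprecated", "Superseded"}


def check_adr(text: str) -> list:
    """Hypothetical helper: return the format problems found in an ADR draft."""
    problems = []

    # Assumption: the ADR id is numeric, e.g. "# ADR-7: Event bus".
    if not re.search(r"^# ADR-\d+: \S", text, re.MULTILINE):
        problems.append("missing title")

    # Assumption: a filled-in ADR carries exactly one status value.
    status = re.search(r"^\*\*Status:\*\* (.+?)[ \t]*$", text, re.MULTILINE)
    if status is None or status.group(1) not in STATUSES:
        problems.append("invalid status")

    # Collect level-2 headings and report required ones that are absent.
    headings = set(re.findall(r"^## (.+?)[ \t]*$", text, re.MULTILINE))
    problems += [
        f"missing section: {name}"
        for name in REQUIRED_SECTIONS
        if name not in headings
    ]

    # Assumption: a decision needs at least two options to compare.
    options = re.findall(r"^### Option [A-Z]: \S", text, re.MULTILINE)
    if len(options) < 2:
        problems.append("fewer than two options")
    return problems


# Hypothetical incomplete draft: one option, last three sections absent.
draft = "\n".join([
    "# ADR-7: Event bus",
    "**Status:** Proposed",
    "## Context",
    "## Decision",
    "## Options Considered",
    "### Option A: Kafka",
])

for problem in check_adr(draft):
    print(problem)
```

A check like this only confirms that the structure is present. It says nothing about whether the trade-off reasoning holds up.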

## If Connectors Available

If **~~knowledge base** is connected:
- Search for prior ADRs and design docs
- Find relevant technical context

If **~~project tracker** is connected:
- Link to related epics and tickets
- Create implementation tasks

## Tips

1. **State constraints upfront**: A constraint like "We need to ship in 2 weeks" or "Must handle 10K rps" can rule options in or out, so it shapes the recommendation.
2. **Name your options**: Even if you're leaning one way, listing the alternatives explicitly lets me give a more balanced analysis.
3. **Include non-functional requirements**: Latency, cost, team expertise, and maintenance burden matter as much as features.
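One way these tips can fit together is to treat constraints as hard filters, then rank the surviving options on non-functional requirements. Here is a minimal sketch using a weighted sum, which is an assumed technique rather than one this skill prescribes. Only the 2-week and 10K rps limits come from the tips. The options, weights, scores, and the `rank_options` helper are hypothetical.

```python
from dataclasses import dataclass

# Hard constraints from tip 1.
MIN_RPS = 10_000
MAX_WEEKS = 2

# Hypothetical weights for the non-functional requirements in tip 3.
WEIGHTS = {"latency": 3, "cost": 2, "expertise": 3, "maintenance": 2}


@dataclass
class Option:
    name: str
    max_rps: int        # estimated peak throughput
    weeks_to_ship: int  # estimated delivery time
    scores: dict        # assumed scale: 1 (poor) to 5 (good) per dimension


def rank_options(options: list) -> list:
    """Hypothetical helper: drop infeasible options, rank the rest best-first."""
    feasible = [
        o for o in options
        if o.max_rps >= MIN_RPS and o.weeks_to_ship <= MAX_WEEKS
    ]
    totals = [
        (o.name, sum(weight * o.scores[dim] for dim, weight in WEIGHTS.items()))
        for o in feasible
    ]
    return sorted(totals, key=lambda pair: pair[1], reverse=True)


# Hypothetical named options (tip 2); every number is illustrative only.
options = [
    Option("Option A", 50_000, 4,
           {"latency": 5, "cost": 2, "expertise": 2, "maintenance": 2}),
    Option("Option B", 12_000, 2,
           {"latency": 4, "cost": 3, "expertise": 5, "maintenance": 4}),
    Option("Option C", 15_000, 1,
           {"latency": 3, "cost": 4, "expertise": 2, "maintenance": 5}),
]

print(rank_options(options))  # [('Option B', 41), ('Option C', 33)]
```

Option A has the highest throughput but misses the 2-week deadline, so it is never scored. Filtering first keeps a strong score from hiding a violated constraint. The totals depend heavily on the chosen weights, so they work best as input to the trade-off analysis, not as a replacement for it.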
