---
name: code-review
description: Review code changes for security, performance, and correctness. Trigger with a PR URL or diff, "review this before I merge", "is this code safe?", or when checking a change for N+1 queries, injection risks, missing edge cases, or error handling gaps.
argument-hint: "<PR URL, diff, or file path>"
---

# /code-review

> If you see unfamiliar placeholders or need to check which tools are connected, see [CONNECTORS.md](../../CONNECTORS.md).

Review code changes with a structured lens on security, performance, correctness, and maintainability.

## Usage

```
/code-review <PR URL, diff, or file path>
```

Review the provided code changes: @$1

If no PR URL, diff, or file path is provided, ask what to review.

## How It Works

```
┌─────────────────────────────────────────────────────────────────┐
│                           CODE REVIEW                           │
├─────────────────────────────────────────────────────────────────┤
│  STANDALONE (always works)                                      │
│  ✓ Paste a diff or PR URL, or point to files                    │
│  ✓ Security audit (OWASP Top 10, injection, auth)               │
│  ✓ Performance review (N+1, memory leaks, complexity)           │
│  ✓ Correctness (edge cases, error handling, race conditions)    │
│  ✓ Maintainability (naming, structure, readability)             │
│  ✓ Actionable suggestions with code examples                    │
├─────────────────────────────────────────────────────────────────┤
│  SUPERCHARGED (when you connect your tools)                     │
│  + Source control: Pull PR diff automatically                   │
│  + Project tracker: Link findings to tickets                    │
│  + Knowledge base: Check against team coding standards          │
└─────────────────────────────────────────────────────────────────┘
```

## Review Dimensions

### Security
- SQL injection, XSS, CSRF
- Authentication and authorization flaws
- Secrets or credentials in code
- Insecure deserialization
- Path traversal
- SSRF
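
A minimal sketch of two of these findings, SQL injection and path traversal, with one possible fix for each. SQLite, the `users` table, and all function names are hypothetical choices for illustration.

```python
import sqlite3
from pathlib import Path

# Assumption: hypothetical in-memory table, for illustration only.
conn = sqlite3.connect(":memory:")
conn.execute("CREATE TABLE users (name TEXT, email TEXT)")
conn.executemany(
    "INSERT INTO users VALUES (?, ?)",
    [("alice", "alice@example.com"), ("bob", "bob@example.com")],
)


def find_email_unsafe(name: str) -> list:
    # Flag: input is spliced into the SQL text and can rewrite the query.
    return conn.execute(f"SELECT email FROM users WHERE name = '{name}'").fetchall()


def find_email(name: str) -> list:
    # Fix: a bound parameter is treated as a value, never as SQL.
    return conn.execute("SELECT email FROM users WHERE name = ?", (name,)).fetchall()


def resolve_upload(root: str, user_path: str) -> Path:
    # Resolve ".." and symlinks first, then reject anything outside root.
    base = Path(root).resolve()
    target = (base / user_path).resolve()
    if target != base and base not in target.parents:
        raise ValueError(f"path escapes {base}")
    return target


payload = "' OR '1'='1"
print(len(find_email_unsafe(payload)))  # 2: every row leaks
print(len(find_email(payload)))         # 0: no user has that literal name
```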

### Performance
- N+1 queries
- Unnecessary memory allocations
- Algorithmic complexity (O(n²) in hot paths)
- Missing database indexes
- Unbounded queries or loops
- Resource leaks
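
An N+1 query runs one query to fetch N rows, then one more query per row. A minimal sketch of the pattern and a `JOIN`-based fix, assuming SQLite and a hypothetical `orders`/`customers` schema:

```python
import sqlite3

# Assumption: hypothetical schema and rows, for illustration only.
conn = sqlite3.connect(":memory:")
conn.executescript("""
    CREATE TABLE customers (id INTEGER PRIMARY KEY, name TEXT);
    CREATE TABLE orders (id INTEGER PRIMARY KEY, customer_id INTEGER);
    INSERT INTO customers VALUES (1, 'alice'), (2, 'bob');
    INSERT INTO orders VALUES (10, 1), (11, 2), (12, 1);
""")


def order_owners_n_plus_one() -> list:
    orders = conn.execute("SELECT id, customer_id FROM orders ORDER BY id").fetchall()
    result = []
    for order_id, customer_id in orders:
        # Flag: one extra query per order.
        (name,) = conn.execute(
            "SELECT name FROM customers WHERE id = ?", (customer_id,)
        ).fetchone()
        result.append((order_id, name))
    return result


def order_owners() -> list:
    # Fix: a single query returns the same rows.
    return conn.execute(
        "SELECT o.id, c.name FROM orders o "
        "JOIN customers c ON c.id = o.customer_id ORDER BY o.id"
    ).fetchall()


def count_queries(fn) -> int:
    # Record each statement SQLite executes while fn runs.
    statements = []
    conn.set_trace_callback(statements.append)
    fn()
    conn.set_trace_callback(None)
    return len(statements)


print(count_queries(order_owners_n_plus_one))  # 4: 1 + 3 orders
print(count_queries(order_owners))             # 1
```

A query call inside a loop over query results is the usual sign to look for in a diff.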

### Correctness
- Edge cases (empty input, null, overflow)
- Race conditions and concurrency issues
- Error handling and propagation
- Off-by-one errors
- Type safety
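
Off-by-one errors often show up only at boundaries, so probing empty input and exact multiples tends to expose them. A minimal sketch using a hypothetical pagination helper:

```python
# Assumption: both helpers are hypothetical, for illustration only.
def page_count_buggy(total: int, page_size: int) -> int:
    # Flag: adds a phantom page when total is 0 or an exact multiple.
    return total // page_size + 1


def page_count(total: int, page_size: int) -> int:
    # Reject invalid input explicitly instead of returning a wrong answer.
    if total < 0 or page_size <= 0:
        raise ValueError("total must be >= 0 and page_size must be > 0")
    # Ceiling division: a partial last page counts, an empty one does not.
    return (total + page_size - 1) // page_size


for total in (0, 20, 21):
    print(total, page_count_buggy(total, 10), page_count(total, 10))
# 0 1 0
# 20 3 2
# 21 3 3
```

The two versions agree on `21`, so a test suite without boundary values would miss the bug.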

### Maintainability
- Naming clarity
- Single responsibility
- Duplication
- Test coverage
- Documentation for non-obvious logic
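
A minimal before/after sketch of a naming and duplication suggestion. The function names, customer tiers, and discount rates are all hypothetical.

```python
# Assumption: tiers and rates are made up for illustration.
def calc(p, t):
    # Flag: opaque names, magic numbers, and the same formula repeated per branch.
    if t == "member":
        return p - p * 10 // 100
    if t == "staff":
        return p - p * 25 // 100
    return p


DISCOUNT_PERCENT_BY_TIER = {"member": 10, "staff": 25}


def discounted_price_cents(price_cents: int, tier: str) -> int:
    """Return the price after the tier discount; unknown tiers pay full price.

    Prices are integer cents to avoid floating-point rounding errors.
    """
    percent = DISCOUNT_PERCENT_BY_TIER.get(tier, 0)
    return price_cents - price_cents * percent // 100


print(discounted_price_cents(1000, "member"))  # 900
```

The behavior is unchanged, which is why a finding like this fits under Suggestions rather than Critical Issues.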

## Output

```markdown
## Code Review: [PR title or file]

### Summary
[1-2 sentence overview of the changes and overall quality]

### Critical Issues
| # | File | Line | Issue | Severity |
|---|------|------|-------|----------|
| 1 | [file] | [line] | [description] | 🔴 Critical |

### Suggestions
| # | File | Line | Suggestion | Category |
|---|------|------|------------|----------|
| 1 | [file] | [line] | [description] | Performance |

### What Looks Good
- [Positive observations]

### Verdict
[Approve / Request Changes / Needs Discussion]
```

## If Connectors Available

If **~~source control** is connected:
- Pull the PR diff automatically from the URL
- Check CI status and test results

If **~~project tracker** is connected:
- Link findings to related tickets
- Verify the PR addresses the stated requirements

If **~~knowledge base** is connected:
- Check changes against team coding standards and style guides

## Tips

1. **Provide context**: "This is a hot path" or "This handles PII" helps me focus.
2. **Specify concerns**: "Focus on security" narrows the review.
3. **Include tests**: I'll check test coverage and quality too.
