---
name: debug
description: Structured debugging session to reproduce, isolate, diagnose, and fix an issue. Trigger with an error message or stack trace, with phrases like "this works in staging but not prod" or "something broke after the deploy", or when behavior diverges from what is expected and the cause isn't obvious.
argument-hint: "<error message or problem description>"
---

# /debug

> If you see unfamiliar placeholders or need to check which tools are connected, see [CONNECTORS.md](../../CONNECTORS.md).

Run a structured debugging session to find the root cause of an issue and fix it.

## Usage

```
/debug $ARGUMENTS
```

## How It Works

```
┌─────────────────────────────────────────────────────────────────┐
│                              DEBUG                              │
├─────────────────────────────────────────────────────────────────┤
│  Step 1: REPRODUCE                                              │
│  ✓ Understand the expected vs. actual behavior                  │
│  ✓ Identify exact reproduction steps                            │
│  ✓ Determine scope (when did it start? who is affected?)        │
│                                                                 │
│  Step 2: ISOLATE                                                │
│  ✓ Narrow down the component, service, or code path             │
│  ✓ Check recent changes (deploys, config changes, dependencies) │
│  ✓ Review logs and error messages                               │
│                                                                 │
│  Step 3: DIAGNOSE                                               │
│  ✓ Form hypotheses and test them                                │
│  ✓ Trace the code path                                          │
│  ✓ Identify root cause (not just symptoms)                      │
│                                                                 │
│  Step 4: FIX                                                    │
│  ✓ Propose a fix with explanation                               │
│  ✓ Consider side effects and edge cases                         │
│  ✓ Suggest tests to prevent regression                          │
└─────────────────────────────────────────────────────────────────┘
```
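
The four steps can be sketched on a toy bug. This is a minimal illustration rather than a prescribed method: `average_latency`, the sample input, and every helper name are hypothetical, and isolation is done here with one simple technique (a single greedy pass that shrinks the failing input).

```python
def average_latency(samples):
    """Hypothetical buggy function under investigation."""
    return sum(samples) / len(samples)


def reproduces(samples):
    """Step 1 (reproduce): True only for the reported TypeError."""
    try:
        average_latency(samples)
    except TypeError:
        return True
    except ZeroDivisionError:
        return False  # a different failure, not the one reported
    return False


def shrink(items, still_fails):
    """Step 2 (isolate): drop each element whose removal keeps the failure."""
    i = 0
    while i < len(items):
        candidate = items[:i] + items[i + 1:]
        if still_fails(candidate):
            items = candidate  # element was irrelevant, discard it
        else:
            i += 1  # element is needed to trigger the bug, keep it
    return items


reported_input = [120, 90, None, 150]  # hypothetical data
minimal_input = shrink(reported_input, reproduces)  # -> [None]

# Step 3 (diagnose): if None is the cause, removing it should stop the failure.
hypothesis_holds = not reproduces([s for s in reported_input if s is not None])


def average_latency_fixed(samples):
    """Step 4 (fix): skip missing samples and handle the all-missing edge case."""
    valid = [s for s in samples if s is not None]
    return sum(valid) / len(valid) if valid else None


# Regression checks built from the reported and the minimal inputs.
assert average_latency_fixed(reported_input) == 120.0
assert average_latency_fixed(minimal_input) is None
```

Matching only the reported exception keeps the shrinking step from drifting onto an unrelated failure, and the minimal input doubles as the regression test case.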

## What I Need From You

Tell me about the problem. Any of these help:
- Error message or stack trace
- Steps to reproduce
- What changed recently
- Logs or screenshots
- Expected vs. actual behavior

## Output

```markdown
## Debug Report: [Issue Summary]

### Reproduction
- **Expected**: [What should happen]
- **Actual**: [What happens instead]
- **Steps**: [How to reproduce]

### Root Cause
[Explanation of why the bug occurs]

### Fix
[Code changes or configuration fixes needed]

### Prevention
- [Test to add]
- [Guard to put in place]
```
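
As a rough sketch of how the template above gets filled in, the snippet below renders it from structured fields. The `DebugReport` class and all of the example values are hypothetical; only the section layout comes from the template.

```python
from dataclasses import dataclass


@dataclass
class DebugReport:
    """Hypothetical container with one field per template placeholder."""
    summary: str
    expected: str
    actual: str
    steps: str
    root_cause: str
    fix: str
    prevention: list[str]

    def to_markdown(self) -> str:
        """Emit the sections in the same order as the template."""
        lines = [
            f"## Debug Report: {self.summary}",
            "",
            "### Reproduction",
            f"- **Expected**: {self.expected}",
            f"- **Actual**: {self.actual}",
            f"- **Steps**: {self.steps}",
            "",
            "### Root Cause",
            self.root_cause,
            "",
            "### Fix",
            self.fix,
            "",
            "### Prevention",
        ]
        lines += [f"- {item}" for item in self.prevention]
        return "\n".join(lines)


# All values below are made up for illustration.
report = DebugReport(
    summary="Large uploads rejected in prod",
    expected="A 5 MB upload succeeds",
    actual="The upload is rejected as too large",
    steps="Upload a 5 MB file in prod",
    root_cause="Prod sets a lower request size limit than staging.",
    fix="Raise the prod limit to match staging.",
    prevention=["Add a large-upload test", "Alert on config drift"],
)
print(report.to_markdown())
```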

## If Connectors Are Available

If **~~monitoring** is connected:
- Pull logs, error rates, and metrics around the time of the issue
- Show recent deploys and config changes that may correlate
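
One plausible way to correlate the two is to find when the error rate first spiked, then list the changes that landed shortly before. This sketch assumes the monitoring data has already been pulled into `(timestamp, value)` pairs; the function names, the 5% threshold, the one-hour window, and the data are all hypothetical.

```python
from datetime import datetime, timedelta


def first_spike(error_rates, threshold):
    """Return the earliest timestamp whose error rate exceeds threshold."""
    return next((t for t, rate in sorted(error_rates) if rate > threshold), None)


def changes_before(events, spike, window):
    """Return changes within `window` before the spike, most recent first."""
    recent = [(t, desc) for t, desc in events if spike - window <= t <= spike]
    return [desc for _, desc in sorted(recent, reverse=True)]


def at(hour, minute):
    """Shorthand for a time on an arbitrary example day."""
    return datetime(2024, 1, 15, hour, minute)


# Hypothetical monitoring data.
error_rates = [(at(14, 0), 0.01), (at(14, 10), 0.12), (at(14, 20), 0.15)]
events = [
    (at(9, 0), "deploy web"),
    (at(13, 30), "config change"),
    (at(14, 5), "deploy api"),
    (at(14, 20), "deploy worker"),
]

spike = first_spike(error_rates, threshold=0.05)  # assumed threshold
suspects = changes_before(events, spike, timedelta(hours=1))  # assumed window
print(suspects)  # -> ['deploy api', 'config change']
```

Proximity in time only produces suspects; each one is still a hypothesis to test in the diagnose step.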

If **~~source control** is connected:
- Identify recent commits and PRs that touched affected code paths
- Check if the issue correlates with a specific change
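
Both checks can be sketched over an in-memory commit list: filter by path, and binary-search for the first bad commit (the idea behind `git bisect`). The sketch assumes a linear history, ordered oldest to newest, where the first commit is good, the last is bad, and the bug persists once introduced. The commit data and helper names are hypothetical.

```python
def touching(commits, path_prefix):
    """Return IDs of commits that changed a file under path_prefix."""
    return [
        c["id"] for c in commits
        if any(f.startswith(path_prefix) for f in c["files"])
    ]


def first_bad(commits, is_bad):
    """Binary search. Invariant: commits[lo] is good, commits[hi] is bad."""
    lo, hi = 0, len(commits) - 1
    while hi - lo > 1:
        mid = (lo + hi) // 2
        if is_bad(commits[mid]):
            hi = mid  # bug already present, look earlier
        else:
            lo = mid  # bug not yet present, look later
    return commits[hi]["id"]


# Hypothetical history: c2 and c5 touch api/, the rest touch docs/.
history = [
    {"id": f"c{i}", "files": ["api/upload.py" if i in (2, 5) else "docs/index.md"]}
    for i in range(8)
]


def fails_at(commit):
    """Stand-in for checking out the commit and running the reproduction."""
    return int(commit["id"][1:]) >= 5  # assume c5 introduced the bug


print(touching(history, "api/"))     # -> ['c2', 'c5']
print(first_bad(history, fails_at))  # -> c5
```

In a real repository, `git log -- <path>` covers the path filter and `git bisect run <cmd>` automates the search, which needs roughly log2(n) checks for n commits.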

If **~~project tracker** is connected:
- Search for related bug reports or known issues
- Create a ticket for the fix once identified
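
A tracker's own search is usually the first choice. As a minimal sketch of what "related" can mean, the snippet below ranks ticket titles by word overlap (Jaccard similarity) with the error message. The ticket IDs, titles, function names, and the 0.3 cutoff are hypothetical.

```python
import re


def words(text):
    """Lowercase alphabetic tokens; digits (timings, ports) are ignored."""
    return set(re.findall(r"[a-z]+", text.lower()))


def related_tickets(error, tickets, min_score=0.3):  # assumed cutoff
    """Return ticket IDs scoring at least min_score, best match first."""
    query = words(error)
    scored = []
    for ticket_id, title in tickets.items():
        title_words = words(title)
        union = query | title_words
        # Jaccard similarity: shared words divided by all distinct words.
        score = len(query & title_words) / len(union) if union else 0.0
        if score >= min_score:
            scored.append((score, ticket_id))
    return [ticket_id for _, ticket_id in sorted(scored, reverse=True)]


# Hypothetical tracker contents and error message.
tickets = {
    "BUG-1": "Timeout calling payments service",
    "BUG-2": "Login page renders blank",
    "BUG-3": "Connection refused by payments service",
}
error = "Connection timeout after 30000 ms calling payments service"
print(related_tickets(error, tickets))  # -> ['BUG-1', 'BUG-3']
```

Running a search like this before filing helps avoid opening a duplicate ticket.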

## Tips

1. **Share error messages exactly** — Don't paraphrase. The exact text matters.
2. **Mention what changed** — Recent deploys, dependency updates, and config changes are top suspects.
3. **Include context** — "This works in staging but not prod" or "Only affects large payloads" narrows things fast.
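
To show why that context helps: "works in staging but not prod" points at whatever differs between the two environments, which is often a short list. A minimal sketch, assuming both configs are flat dictionaries; the keys, values, and `config_diff` helper are hypothetical.

```python
UNSET = "<unset>"  # placeholder for a key missing from one environment


def config_diff(staging, prod):
    """Map each differing key to its (staging, prod) values."""
    diff = {}
    for key in sorted(staging.keys() | prod.keys()):
        pair = (staging.get(key, UNSET), prod.get(key, UNSET))
        if pair[0] != pair[1]:
            diff[key] = pair
    return diff


# Hypothetical settings for the two environments.
staging = {"timeout_s": 30, "max_body_mb": 10, "cache": "on"}
prod = {"timeout_s": 30, "max_body_mb": 1, "cache": "on", "strict_tls": True}

for key, (in_staging, in_prod) in config_diff(staging, prod).items():
    print(f"{key}: staging={in_staging} prod={in_prod}")
```

Combined with "only affects large payloads", the `max_body_mb` difference in this example would be the first hypothesis to test.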
