---
name: deploy-checklist
description: Pre-deployment verification checklist. Use when about to ship a release, deploying a change with database migrations or feature flags, verifying CI status and approvals before going to production, or documenting rollback triggers ahead of time.
argument-hint: "[service or release name]"
---

# /deploy-checklist

> If you see unfamiliar placeholders or need to check which tools are connected, see [CONNECTORS.md](../../CONNECTORS.md).

Generate a pre-deployment checklist to verify readiness before shipping.

## Usage

```
/deploy-checklist $ARGUMENTS
```

## Output

```markdown
## Deploy Checklist: [Service/Release]
**Date:** [Date] | **Deployer:** [Name]

### Pre-Deploy
- [ ] All tests passing in CI
- [ ] Code reviewed and approved
- [ ] No known critical bugs in release
- [ ] Database migrations tested (if applicable)
- [ ] Feature flags configured (if applicable)
- [ ] Rollback plan documented
- [ ] On-call team notified

### Deploy
- [ ] Deploy to staging and verify
- [ ] Run smoke tests
- [ ] Deploy to production (canary if available)
- [ ] Monitor error rates and latency for 15 min
- [ ] Verify key user flows

### Post-Deploy
- [ ] Confirm metrics are nominal
- [ ] Update release notes / changelog
- [ ] Notify stakeholders
- [ ] Close related tickets

### Rollback Triggers
- Error rate exceeds [X]%
- P50 latency exceeds [X]ms
- [Critical user flow] fails
```
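
The rollback triggers work best when they can be checked mechanically. Here is a minimal sketch, assuming you already have the current error rate, P50 latency, and a pass/fail result for the critical flow. `Thresholds`, `fired_triggers`, and the numbers are hypothetical stand-ins for the `[X]` placeholders.

```python
from dataclasses import dataclass


@dataclass(frozen=True)
class Thresholds:
    """The [X] values from the checklist (hypothetical field names)."""
    max_error_rate_pct: float
    max_p50_latency_ms: float


def fired_triggers(limits, error_rate_pct, p50_latency_ms, critical_flow_ok):
    """Return the name of every rollback trigger that fired."""
    fired = []
    # "Exceeds" is read as strictly greater than the limit.
    if error_rate_pct > limits.max_error_rate_pct:
        fired.append("error rate")
    if p50_latency_ms > limits.max_p50_latency_ms:
        fired.append("p50 latency")
    if not critical_flow_ok:
        fired.append("critical flow")
    return fired


# Illustrative values only, not recommended thresholds.
limits = Thresholds(max_error_rate_pct=1.0, max_p50_latency_ms=200.0)
print(fired_triggers(limits, 2.5, 150.0, True))  # ['error rate']
```

Any non-empty result means roll back, and the list tells the on-call team why.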

## Customization

Tell me about your deploy and I'll customize the checklist:
- "We use feature flags" → adds flag verification steps
- "This includes a database migration" → adds migration-specific checks
- "This is a breaking API change" → adds consumer notification steps
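
One way to picture this is a lookup from deploy traits to extra checklist items. In this minimal sketch, the trait names, the step wording, and `extra_checks` are all hypothetical examples rather than a fixed list.

```python
# Hypothetical traits and steps; replace them with your team's own.
EXTRA_STEPS = {
    "feature_flags": ["Flag defaults verified", "Flag can be turned off without a deploy"],
    "db_migration": ["Migration rehearsed on staging", "Backup or reverse migration ready"],
    "breaking_api": ["API consumers notified", "Upgrade notes shared with consumers"],
}


def extra_checks(traits):
    """Render the extra steps for each trait as Markdown checkboxes."""
    lines = []
    for trait in traits:
        # An unknown trait raises KeyError instead of silently adding nothing.
        lines.extend(f"- [ ] {step}" for step in EXTRA_STEPS[trait])
    return lines


print("\n".join(extra_checks(["db_migration", "breaking_api"])))
```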

## If Connectors Available

If **~~source control** is connected:
- Pull the release diff and list of changes
- Verify all PRs in the release are approved and merged
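
The PR check might look like the sketch below once the connector has returned the release's pull requests. The record shape (`id`, `approved`, `merged`), the sample IDs, and `pr_blockers` are assumptions, not a real connector API.

```python
def pr_blockers(pull_requests):
    """List every PR that is unapproved or unmerged, with the reason."""
    blockers = []
    for pr in pull_requests:
        # Assumed fields: id, approved, merged.
        if not pr["approved"]:
            blockers.append(f"{pr['id']}: not approved")
        if not pr["merged"]:
            blockers.append(f"{pr['id']}: not merged")
    return blockers


# Made-up sample data.
release_prs = [
    {"id": "pr-a", "approved": True, "merged": True},
    {"id": "pr-b", "approved": True, "merged": False},
]
print(pr_blockers(release_prs))  # ['pr-b: not merged']
```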

If **~~CI/CD** is connected:
- Check build and test status automatically
- Verify the pipeline is green before deploying
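
A minimal sketch of the "green" check, assuming the connector reports one status string per job. The `"success"` value, the job names, and `pipeline_is_green` are hypothetical; CI systems name their statuses differently.

```python
def pipeline_is_green(job_statuses):
    """True only if at least one job ran and every job succeeded."""
    # "success" is an assumed status name; pending or failed jobs block the deploy.
    return bool(job_statuses) and all(
        status == "success" for status in job_statuses.values()
    )


# Made-up job names.
print(pipeline_is_green({"build": "success", "test": "pending"}))  # False
```

Treating an empty result as not green avoids passing the check when no pipeline ran at all.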

If **~~monitoring** is connected:
- Pre-fill rollback trigger thresholds from current baselines
- Set up a post-deploy watch on those metrics
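
One simple way to pre-fill thresholds is to multiply each baseline by a headroom factor. This is a sketch under that assumption: `suggest_thresholds`, the multipliers, the error-rate floor, and the sample numbers are all hypothetical and should be tuned per service.

```python
from statistics import median


def suggest_thresholds(errors, requests, latencies_ms,
                       error_factor=2.0, latency_factor=1.5, min_error_pct=0.1):
    """Derive rollback thresholds from baseline metrics (assumed factors)."""
    baseline_error_pct = 100.0 * errors / requests
    baseline_p50_ms = median(latencies_ms)  # P50 is the median
    return {
        # The floor keeps a zero-error baseline from producing a 0% threshold.
        "error_rate_pct": max(baseline_error_pct * error_factor, min_error_pct),
        "p50_latency_ms": baseline_p50_ms * latency_factor,
    }


# Made-up baseline: 5 errors in 1000 requests, median latency 120 ms.
print(suggest_thresholds(5, 1000, [100, 120, 140]))
# {'error_rate_pct': 1.0, 'p50_latency_ms': 180.0}
```

Treat the result as a starting point for the `[X]` values and review it before the deploy.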

## Tips

1. **Run before every deploy**: Include the routine ones. Checklists prevent "I forgot to..." mistakes.
2. **Customize once, reuse**: Tell me your stack and I'll remember your deploy process.
3. **Include rollback criteria**: Decide when to roll back before you deploy, not during the rollout.
