---
name: documentation
description: Write and maintain technical documentation. Trigger with "write docs for", "document this", "create a README", "write a runbook", "onboarding guide", or when the user needs help with any form of technical writing, such as API docs, architecture docs, or operational runbooks.
---

# Technical Documentation

Write clear, maintainable technical documentation for different audiences and purposes.

## Document Types

### README
- What the project is and why it exists
- Quick start (under 5 minutes to first success)
- Configuration and usage
- Contributing guide
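
One way to confirm a draft covers this outline is to check its headings. This is a minimal sketch, assuming ATX (`#`) headings; the section names and the `missing_sections` helper are hypothetical and should match the project's own conventions.

```python
import re

# Assumption: hypothetical heading names, one per item in the README outline.
REQUIRED_SECTIONS = ["Overview", "Quick start", "Configuration", "Contributing"]


def missing_sections(readme: str) -> list[str]:
    """Return the required sections that have no matching heading."""
    # Collect the text of every line that looks like an ATX heading, lowercased.
    headings = {
        match.group(1).strip().lower()
        for match in re.finditer(r"^#{1,6}[ \t]+(.+)$", readme, flags=re.MULTILINE)
    }
    return [name for name in REQUIRED_SECTIONS if name.lower() not in headings]


draft = "# my-tool\n\n## Overview\n\n## Quick start\n"
print(missing_sections(draft))  # ['Configuration', 'Contributing']
```

The regex also matches `#` comments inside fenced code, so a real Markdown parser would be stricter.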

### API Documentation
- Endpoint reference with request/response examples
- Authentication and error codes
- Rate limits and pagination
- SDK examples
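
An SDK example is most useful when it covers pagination, rate limits, and errors together. This is a rough sketch, assuming cursor-based pagination and HTTP 429 for rate limiting; `list_all`, `fetch`, and the response fields (`status`, `items`, `next_cursor`, `retry_after`) are hypothetical and do not come from any real API.

```python
import time
from typing import Callable, Iterator, Optional

# Assumption: hypothetical client call that takes a cursor and returns a dict.
Fetch = Callable[[Optional[str]], dict]


def list_all(fetch: Fetch, max_retries: int = 3) -> Iterator[dict]:
    """Yield items from every page, retrying rate-limited requests."""
    cursor: Optional[str] = None
    retries = 0
    while True:
        response = fetch(cursor)
        if response["status"] == 429:
            if retries >= max_retries:
                raise RuntimeError("rate limit retries exhausted")
            retries += 1
            # Wait as long as the server asks, then request the same page again.
            time.sleep(response.get("retry_after", 1))
            continue
        if response["status"] != 200:
            raise RuntimeError(f"request failed with status {response['status']}")
        retries = 0
        yield from response["items"]
        cursor = response.get("next_cursor")
        if cursor is None:  # No cursor means this was the last page.
            return


# Canned responses stand in for a live server.
canned = iter([
    {"status": 200, "items": [{"id": 1}], "next_cursor": "p2"},
    {"status": 429, "retry_after": 0},
    {"status": 200, "items": [{"id": 2}], "next_cursor": None},
])
ids = [item["id"] for item in list_all(lambda cursor: next(canned))]
print(ids)  # [1, 2]
```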

### Runbook
- When to use this runbook
- Prerequisites and access needed
- Step-by-step procedure
- Rollback steps
- Escalation path
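
The procedure, rollback, and escalation items fit together as one flow. A minimal sketch, assuming each step has a matching undo action and that completed steps are undone in reverse order; `Step`, `execute`, and the step names are hypothetical.

```python
from dataclasses import dataclass
from typing import Callable


@dataclass
class Step:
    """Hypothetical runbook step paired with its rollback action."""
    name: str
    run: Callable[[], None]
    rollback: Callable[[], None]


def execute(steps: list[Step], escalate: Callable[[str], None]) -> bool:
    """Run steps in order; on failure, roll back completed steps and escalate."""
    completed: list[Step] = []
    for step in steps:
        try:
            step.run()
        except Exception as exc:
            try:
                # Assumption: undoing in reverse order restores the prior state.
                for prior in reversed(completed):
                    prior.rollback()
            finally:
                # Escalate even if a rollback action itself raises.
                escalate(f"{step.name} failed: {exc}")
            return False
        completed.append(step)
    return True


def failing_deploy() -> None:
    raise RuntimeError("health check timed out")


log: list[str] = []
runbook = [
    Step("drain", lambda: log.append("drain"), lambda: log.append("undrain")),
    Step("deploy", failing_deploy, lambda: log.append("revert")),
]
ok = execute(runbook, escalate=log.append)
print(log)  # ['drain', 'undrain', 'deploy failed: health check timed out']
```

Writing each rollback next to its step makes it obvious when a step has no safe undo, which is worth calling out in the runbook itself.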

### Architecture Doc
- Context and goals
- High-level design with diagrams
- Key decisions and trade-offs
- Data flow and integration points
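
Keeping diagrams as text lets them be reviewed alongside the doc. This sketch assumes Mermaid as the diagram format and node names without spaces; the `to_mermaid` helper and the component names are hypothetical.

```python
# Assumption: hypothetical components, listed as (source, label, destination).
FLOWS = [
    ("Client", "HTTPS", "API"),
    ("API", "writes", "Database"),
    ("API", "publishes", "Queue"),
]


def to_mermaid(flows: list[tuple[str, str, str]]) -> str:
    """Render data flows as a left-to-right Mermaid flowchart."""
    lines = ["flowchart LR"]
    # One labeled arrow per integration point.
    lines.extend(f"    {src} -->|{label}| {dst}" for src, label, dst in flows)
    return "\n".join(lines)


print(to_mermaid(FLOWS))
```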

### Onboarding Guide
- Environment setup
- Key systems and how they connect
- Common tasks with walkthroughs
- Who to ask for what
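
Environment setup is easier to follow when the reader can verify it. A small sketch of a setup check, assuming the requirements are commands on `PATH` and environment variables; `missing_setup` and the listed names are hypothetical placeholders.

```python
import os
import shutil
from typing import Mapping

# Assumption: hypothetical requirements; replace with the team's real list.
TOOLS = ["git", "docker"]
ENV_VARS = ["APP_ENV"]


def missing_setup(
    tools: list[str], env_vars: list[str], env: Mapping[str, str] = os.environ
) -> list[str]:
    """Return one message per missing command or unset (or empty) variable."""
    # shutil.which returns None when the command is not found on PATH.
    problems = [f"install {tool}" for tool in tools if shutil.which(tool) is None]
    problems.extend(f"set {name}" for name in env_vars if not env.get(name))
    return problems


for problem in missing_setup(TOOLS, ENV_VARS):
    print(problem)
```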

## Principles

1. **Write for the reader**: Identify who is reading and what they need to do.
2. **Start with the most useful information**: Don't bury the lede.
3. **Show, don't tell**: Use code examples, commands, and screenshots.
4. **Keep it current**: Outdated docs are worse than no docs, because readers trust them and act on them.
5. **Link, don't duplicate**: Reference other docs instead of copying them, so each fact has one place to update.
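
Linking instead of copying only helps while the links still resolve, so an automated check supports the last two principles. A minimal sketch, assuming inline Markdown links without titles, paths relative to the containing file, and a `docs` directory; `broken_links` is a hypothetical helper and does not check external URLs or anchors.

```python
import re
from pathlib import Path
from urllib.parse import unquote, urlparse

# Assumption: inline links of the form [text](target), with no title.
LINK = re.compile(r"\[[^\]]*\]\(([^)\s]+)\)")


def broken_links(doc: Path) -> list[str]:
    """Return local link targets in doc that do not exist on disk."""
    broken = []
    for target in LINK.findall(doc.read_text(encoding="utf-8")):
        parsed = urlparse(target)
        # Skip external URLs and same-page anchors such as #setup.
        if parsed.scheme or parsed.netloc or not parsed.path:
            continue
        if not (doc.parent / unquote(parsed.path)).exists():
            broken.append(target)
    return broken


if __name__ == "__main__":
    # Assumption: docs live under a hypothetical "docs" directory.
    for path in sorted(Path("docs").rglob("*.md")):
        for link in broken_links(path):
            print(f"{path}: {link}")
```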
