---
name: incident-response
description: Run an incident response workflow (triage, communicate, mitigate, and write the postmortem). Trigger with "we have an incident" or "production is down", when an alert needs a severity assessment, when a status update is due mid-incident, or when writing a blameless postmortem after resolution.
argument-hint: "<incident description or alert>"
---

# /incident-response

> If you see unfamiliar placeholders or need to check which tools are connected, see [CONNECTORS.md](../../CONNECTORS.md).

Manage an incident from detection through postmortem.

## Usage

```
/incident-response $ARGUMENTS
```

## Modes

```
/incident-response new [description]     # Start a new incident
/incident-response update [status]       # Post a status update
/incident-response postmortem            # Generate postmortem from incident data
```

If no mode is specified, ask what phase the incident is in.
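
A minimal sketch of that mode selection, assuming the mode is the first word of `$ARGUMENTS`. The three mode names come from the list above; `parse_args` and its return shape are hypothetical.

```python
from typing import Optional, Tuple

# Mode names listed under "Modes".
MODES = {"new", "update", "postmortem"}


def parse_args(arguments: str) -> Tuple[Optional[str], str]:
    """Hypothetical helper: split the arguments into (mode, remaining text)."""
    text = arguments.strip()
    parts = text.split(maxsplit=1)
    # Assumption: the mode, when present, is the first word (case-insensitive).
    if parts and parts[0].lower() in MODES:
        rest = parts[1] if len(parts) > 1 else ""
        return parts[0].lower(), rest
    # No recognized mode: None signals "ask what phase the incident is in".
    return None, text
```

Returning `None` instead of guessing keeps the decision with the user. A description that happens to begin with "new" or "update" would be read as a mode under this rule, so confirm when the input looks ambiguous.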

## How It Works

```
┌────────────────────────────────────────────────┐
│               INCIDENT RESPONSE                │
├────────────────────────────────────────────────┤
│  Phase 1: TRIAGE                               │
│  ✓ Assess severity (SEV1-4)                    │
│  ✓ Identify affected systems and users         │
│  ✓ Assign roles (IC, comms, responders)        │
│                                                │
│  Phase 2: COMMUNICATE                          │
│  ✓ Draft internal status update                │
│  ✓ Draft customer communication (if needed)    │
│  ✓ Set up war room and cadence                 │
│                                                │
│  Phase 3: MITIGATE                             │
│  ✓ Document mitigation steps taken             │
│  ✓ Track timeline of events                    │
│  ✓ Confirm resolution                          │
│                                                │
│  Phase 4: POSTMORTEM                           │
│  ✓ Blameless postmortem document               │
│  ✓ Timeline reconstruction                     │
│  ✓ Root cause analysis (5 whys)                │
│  ✓ Action items with owners                    │
└────────────────────────────────────────────────┘
```
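
One way to read the diagram is as an ordered checklist, where the current phase is the first one with unfinished work. This sketch assumes that reading; the step keys and `current_phase` are hypothetical names, and customer communication is treated as optional because the diagram marks it "if needed".

```python
from typing import Optional, Set

# Hypothetical keys, one per checklist item, in diagram order.
PHASES = {
    "TRIAGE": {"severity", "affected", "roles"},
    "COMMUNICATE": {"internal_update", "customer_update", "war_room"},
    "MITIGATE": {"mitigation_log", "timeline", "resolution"},
    "POSTMORTEM": {"document", "reconstruction", "root_cause", "action_items"},
}


def current_phase(done: Set[str], customer_facing: bool = True) -> Optional[str]:
    """Return the first phase with unfinished steps, or None if all are done."""
    for phase, steps in PHASES.items():  # dicts preserve insertion order
        # Assumption: the customer update is skipped for internal-only incidents.
        required = steps if customer_facing else steps - {"customer_update"}
        if not required <= done:
            return phase
    return None
```

In practice communication and mitigation overlap, so treat the result as "the earliest gap to close" rather than a strict gate.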

## Severity Classification

| Level | Criteria | Response Time |
|-------|----------|---------------|
| SEV1 | Service down, all users affected | Immediate, all-hands |
| SEV2 | Major feature degraded, many users affected | Within 15 min |
| SEV3 | Minor feature issue, some users affected | Within 1 hour |
| SEV4 | Cosmetic or low-impact issue | Next business day |
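
The table pairs a type of failure with the scope of users affected. A minimal sketch of it as a lookup, assuming hypothetical labels for both inputs; the table does not cover mixed cases (for example, service down for only some users), so the sketch leaves those to a human.

```python
from typing import Optional

# Response times copied from the table.
RESPONSE_TIME = {
    1: "Immediate, all-hands",
    2: "Within 15 min",
    3: "Within 1 hour",
    4: "Next business day",
}

# Assumption: (failure, scope) labels are shorthand for the table's criteria.
RULES = {("down", "all"): 1, ("major", "many"): 2, ("minor", "some"): 3}


def classify(failure: str, scope: str) -> Optional[int]:
    """Hypothetical helper: return the SEV level, or None if no row matches."""
    if failure == "cosmetic":
        return 4  # the SEV4 row does not depend on how many users are affected
    return RULES.get((failure, scope))
```

A `None` result is the cue to ask the incident commander (IC) for a judgment call instead of assigning a level silently.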

## Communication Guidance

Post clear, factual updates at a regular cadence. Each update should state what's happening, who's affected, what we're doing, and when the next update is due.
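
A minimal sketch of a one-line update that carries all four elements. The per-severity intervals are placeholder assumptions (this skill does not prescribe any), and `short_update` is a hypothetical helper.

```python
from datetime import datetime, timedelta, timezone

# Assumption: placeholder intervals; replace them with your team's cadence.
CADENCE = {
    1: timedelta(minutes=15),
    2: timedelta(minutes=30),
    3: timedelta(hours=1),
    4: timedelta(hours=24),
}


def short_update(sev: int, happening: str, affected: str, doing: str,
                 now: datetime) -> str:
    """Build an update; `now` should be timezone-aware."""
    # Commit to a concrete next-update time, expressed in UTC.
    due = (now + CADENCE[sev]).astimezone(timezone.utc)
    return (f"[SEV{sev}] {happening}. Affected: {affected}. "
            f"Doing: {doing}. Next update by {due:%Y-%m-%d %H:%M} UTC.")
```

Making every element a required argument means an update cannot go out with one of them left off.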

## Output — Status Update

```markdown
## Incident Update: [Title]
**Severity:** SEV[1-4] | **Status:** [Investigating / Identified / Monitoring / Resolved]
**Impact:** [Who/what is affected]
**Last Updated:** [Timestamp]

### Current Status
[What we know now]

### Actions Taken
- [Action 1]
- [Action 2]

### Next Steps
- [What's happening next and ETA]

### Timeline
| Time | Event |
|------|-------|
| [HH:MM] | [Event] |
```
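
The severity line and the timeline are the parts of this template easiest to fill in inconsistently. A minimal sketch of rendering them; both function names are hypothetical.

```python
from datetime import datetime
from typing import List, Tuple

# Status values from the template.
STATUSES = ("Investigating", "Identified", "Monitoring", "Resolved")


def render_status_line(sev: int, status: str) -> str:
    """Hypothetical helper: validate and format the severity/status line."""
    if sev not in range(1, 5) or status not in STATUSES:
        raise ValueError(f"invalid severity or status: {sev}, {status}")
    return f"**Severity:** SEV{sev} | **Status:** {status}"


def render_timeline(events: List[Tuple[datetime, str]]) -> str:
    """Hypothetical helper: build the timeline table in chronological order."""
    rows = ["| Time | Event |", "|------|-------|"]
    for when, text in sorted(events):
        # Escape pipes so event text cannot split the table cell.
        safe = text.replace("|", "\\|")
        rows.append(f"| {when:%H:%M} | {safe} |")
    return "\n".join(rows)
```

Sorting at render time lets responders log events in whatever order they learn about them.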

## Output — Postmortem

```markdown
## Postmortem: [Incident Title]
**Date:** [Date] | **Duration:** [X hours] | **Severity:** SEV[X]
**Authors:** [Names] | **Status:** Draft

### Summary
[2-3 sentence plain-language summary]

### Impact
- [Users affected]
- [Duration of impact]
- [Business impact if quantifiable]

### Timeline
| Time (UTC) | Event |
|------------|-------|
| [HH:MM] | [Event] |

### Root Cause
[Detailed explanation of what caused the incident]

### 5 Whys
1. Why did [symptom]? → [Because...]
2. Why did [cause 1]? → [Because...]
3. Why did [cause 2]? → [Because...]
4. Why did [cause 3]? → [Because...]
5. Why did [cause 4]? → [Root cause]

### What Went Well
- [Things that worked]

### What Went Poorly
- [Things that didn't work]

### Action Items
| Action | Owner | Priority | Due Date |
|--------|-------|----------|----------|
| [Action] | [Person] | P0/P1/P2 | [Date] |

### Lessons Learned
[Key takeaways for the team]
```
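
Two fields in this template can be checked mechanically: the duration and the completeness of each action item. A minimal sketch, assuming duration runs from impact start to resolution and that action items are held as dicts with hypothetical keys mirroring the table columns.

```python
from datetime import datetime
from typing import Dict, List

PRIORITIES = {"P0", "P1", "P2"}  # from the Action Items table


def duration_hours(started: datetime, resolved: datetime) -> float:
    """Assumption: duration is impact start to resolution, rounded to 0.1 h."""
    if resolved < started:
        raise ValueError("resolved precedes started")
    return round((resolved - started).total_seconds() / 3600, 1)


def incomplete_actions(items: List[Dict[str, str]]) -> List[str]:
    """Return actions missing an owner, a valid priority, or a due date."""
    return [
        item["action"]
        for item in items
        if not item.get("owner")
        or item.get("priority") not in PRIORITIES
        or not item.get("due")
    ]
```

Computing duration from full timestamps rather than the `HH:MM` cells keeps it correct for incidents that cross midnight.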

## If Connectors Available

If **~~monitoring** is connected:
- Pull alert details and metrics
- Show graphs of affected metrics

If **~~incident management** is connected:
- Create or update incident in PagerDuty/Opsgenie
- Page on-call responders

If **~~chat** is connected:
- Post status updates to incident channel
- Create war room channel
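
The connector rules above amount to a capability check. A minimal sketch that lists the extra steps available for a given set of connectors; `available_steps` is hypothetical, and no real monitoring, paging, or chat API is called.

```python
from typing import List, Set

# Connector placeholders and steps taken from the lists above.
CONNECTOR_STEPS = {
    "~~monitoring": ["Pull alert details and metrics",
                     "Show graphs of affected metrics"],
    "~~incident management": ["Create or update incident",
                              "Page on-call responders"],
    "~~chat": ["Post status updates to incident channel",
               "Create war room channel"],
}


def available_steps(connected: Set[str]) -> List[str]:
    """Hypothetical helper: collect steps for connected tools, ignoring unknown names."""
    return [step
            for name, steps in CONNECTOR_STEPS.items()
            if name in connected
            for step in steps]
```

An empty result is not an error.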

## Tips

1. **Start writing immediately:** Don't wait for complete information. Update as you learn more.
2. **Keep updates factual:** State what we know, what we've done, and what's next. Don't speculate.
3. **Keep postmortems blameless:** Focus on systems and processes, not individuals.
