---
name: standup
description: Generate a standup update from recent activity. Use when preparing for daily standup, summarizing yesterday's commits, PRs, and ticket moves, formatting work into yesterday/today/blockers, or structuring a few rough notes into a shareable update.
argument-hint: "[yesterday | today | blockers]"
---

# /standup

> If you see unfamiliar placeholders or need to check which tools are connected, see [CONNECTORS.md](../../CONNECTORS.md).

Generate a standup update by pulling together recent activity across your tools.

## How It Works

```
┌─────────────────────────────────────────────────────────────────┐
│                             STANDUP                             │
├─────────────────────────────────────────────────────────────────┤
│  STANDALONE (always works)                                      │
│  ✓ Tell me what you worked on and I'll structure it             │
│  ✓ Format for daily standup (yesterday / today / blockers)      │
│  ✓ Keep it concise and action-oriented                          │
├─────────────────────────────────────────────────────────────────┤
│  SUPERCHARGED (when you connect your tools)                     │
│  + Source control: Recent commits and PRs                       │
│  + Project tracker: Ticket status changes                       │
│  + Chat: Relevant discussions and decisions                     │
│  + CI/CD: Build and deploy status                               │
└─────────────────────────────────────────────────────────────────┘
```

## What I Need From You

**Option A: Let me pull it**

If your tools are connected, run `/standup` and I'll gather your recent activity automatically.

**Option B: Tell me what you did**

A rough one-liner is enough, for example: "Worked on the auth migration, reviewed 3 PRs, got blocked on the API rate limiting issue."

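To give a rough feel for how a note like the one in Option B maps onto yesterday / today / blockers, here is a minimal sketch that assumes comma-separated clauses and simple keyword matching. The function name `structure_notes` and the keyword lists are hypothetical, and keyword matching is only a stand-in for actually reading the note.

```python
# Assumption: these keyword lists are illustrative, not part of the skill.
BLOCKER_WORDS = ("blocked", "stuck", "waiting on")
TODAY_WORDS = ("today", "will ", "plan to")


def structure_notes(notes):
    """Hypothetical helper: sort comma-separated clauses into sections."""
    sections = {"Yesterday": [], "Today": [], "Blockers": []}
    for clause in notes.rstrip(".").split(","):
        clause = clause.strip()
        if not clause:
            continue
        lower = clause.lower()
        # Check blockers first so "blocked today" is not filed as planned work.
        if any(word in lower for word in BLOCKER_WORDS):
            key = "Blockers"
        elif any(word in lower for word in TODAY_WORDS):
            key = "Today"
        else:
            key = "Yesterday"  # Default: treat the clause as completed work.
        sections[key].append(clause[0].upper() + clause[1:])
    return sections


print(structure_notes(
    "Worked on the auth migration, reviewed 3 PRs, "
    "got blocked on the API rate limiting issue."
))
```

Substring matching is crude (it would file "unblocked" under blockers), so the result is worth a quick read before sharing.
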
## Output

```markdown
## Standup — [Date]

### Yesterday
- [Completed item with ticket reference if available]
- [Completed item]

### Today
- [Planned item with ticket reference]
- [Planned item]

### Blockers
- [Blocker with context and who can help]
```
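
One way to fill in this template programmatically is sketched here, assuming each section is already a list of strings. The name `render_standup`, the ISO date format, the "None" fallback for empty sections, and the `PROJ-1` ticket key are all assumptions for illustration.

```python
from datetime import date


def render_standup(day, yesterday, today, blockers):
    """Hypothetical helper: fill the standup template with bullet items."""
    # \u2014 is the dash in the template heading; ISO dates are an assumption.
    lines = [f"## Standup \u2014 {day.isoformat()}"]
    sections = (("Yesterday", yesterday), ("Today", today), ("Blockers", blockers))
    for title, items in sections:
        lines += ["", f"### {title}"]
        # Assumption: an empty section shows "None" instead of being dropped.
        lines += [f"- {item}" for item in items] or ["- None"]
    return "\n".join(lines)


# PROJ-1 is a hypothetical ticket reference.
print(render_standup(
    date(2024, 1, 8),
    yesterday=["Worked on the auth migration (PROJ-1)"],
    today=["Finish the auth migration (PROJ-1)"],
    blockers=[],
))
```

Keeping empty sections visible tells readers that "no blockers" was intentional rather than forgotten.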

## If Connectors Are Available

If **~~source control** is connected:
- Pull recent commits and PRs (opened, reviewed, merged)
- Summarize code changes at a high level
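
As a sketch of the commit half of this step, the snippet assumes a local Git checkout, a Monday-to-Friday week, and that "recent" means since the previous workday. The helper names are hypothetical and a real connector may work differently; PR activity is not stored in Git itself, so it is left out.

```python
import subprocess
from datetime import date, timedelta


def previous_workday(today):
    """Hypothetical helper. Assumption: Saturday and Sunday are skipped."""
    day = today - timedelta(days=1)
    while day.weekday() >= 5:  # 5 = Saturday, 6 = Sunday
        day -= timedelta(days=1)
    return day


def git_log_command(author, today):
    """Build a git log call listing the author's commits since the last workday."""
    since = previous_workday(today)
    return [
        "git", "log", "--all", "--no-merges",
        f"--author={author}",
        f"--since={since.isoformat()} 00:00",  # Start at midnight of that day.
        "--pretty=format:%h %s",  # Short hash followed by the subject line.
    ]


def recent_commits(author, today, repo="."):
    """Run the command inside `repo` and return one string per commit."""
    result = subprocess.run(
        git_log_command(author, today),
        cwd=repo, capture_output=True, text=True, check=True,
    )
    return result.stdout.splitlines()
```

Calling `recent_commits("you@example.com", date.today())` (a placeholder address) on a Monday reaches back to Friday, so the weekend does not leave "Yesterday" empty.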

If **~~project tracker** is connected:
- Pull tickets moved to "in progress" or "done"
- Show upcoming sprint items
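
The two ticket lists could be derived roughly as follows. This is a minimal sketch, assuming tickets have already been fetched; the `Ticket` fields, the "to do" status, and the `PROJ-` keys are hypothetical and will differ by tracker.

```python
from dataclasses import dataclass
from datetime import date


@dataclass
class Ticket:
    """Hypothetical ticket shape; real trackers expose different fields."""
    key: str
    status: str
    changed_on: date  # Date of the most recent status change.
    in_sprint: bool


def split_tickets(tickets, since):
    """Return (recently moved tickets, upcoming sprint tickets)."""
    moved = [
        t for t in tickets
        if t.changed_on >= since and t.status in ("in progress", "done")
    ]
    # Assumption: "upcoming" means in the sprint but not yet started.
    upcoming = [t for t in tickets if t.in_sprint and t.status == "to do"]
    return moved, upcoming


sample = [  # Hypothetical ticket keys and dates.
    Ticket("PROJ-1", "done", date(2024, 1, 5), True),
    Ticket("PROJ-2", "done", date(2024, 1, 2), True),
    Ticket("PROJ-3", "to do", date(2024, 1, 2), True),
]
moved, upcoming = split_tickets(sample, since=date(2024, 1, 5))
print([t.key for t in moved], [t.key for t in upcoming])
```

Moved tickets are natural candidates for "Yesterday" and upcoming ones for "Today".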

If **~~chat** is connected:
- Scan for relevant discussions and decisions
- Flag threads needing your response
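
One plausible rule for "needs your response" is that someone mentioned you after your last message in the thread. The sketch assumes that rule, messages given as `(author, text)` pairs in chronological order, and `@name` mentions; `needs_response` and the user names are hypothetical.

```python
import re


def needs_response(messages, me):
    """Hypothetical helper: True if `me` was mentioned after their last reply."""
    # \b keeps "@sam" from matching "@samantha".
    mention = re.compile(rf"@{re.escape(me)}\b")
    pending = False
    for author, text in messages:  # Assumption: oldest message first.
        if author == me:
            pending = False  # Replying clears any earlier mention.
        elif mention.search(text):
            pending = True
    return pending


thread = [  # Hypothetical users and messages.
    ("alex", "@sam can you review this?"),
    ("sam", "Done."),
    ("alex", "@sam one more question about rate limits"),
]
print(needs_response(thread, "sam"))
```

This rule misses questions that do not tag you, so it works better as a first filter than as a complete list.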

## Tips

1. **Run it every morning**: Build the habit so you never scramble for standup notes.
2. **Add context**: After I generate the update, add any nuance about blockers or priorities.
3. **Pick a share format**: Ask me to format the update for Slack, email, or your team's standup tool.
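
To illustrate the last tip, here is a small sketch that adapts the Markdown update to other destinations. It assumes Slack messages use single asterisks for bold in place of headings and that the email is plain text; `reformat_standup` and the target names are hypothetical.

```python
def reformat_standup(markdown, target):
    """Hypothetical helper: adapt the update for "slack" or plain-text "email"."""
    if target not in ("slack", "email"):
        raise ValueError(f"unsupported target: {target}")
    out = []
    for line in markdown.splitlines():
        if line.startswith("#"):
            title = line.lstrip("#").strip()
            # Assumption: bold titles for Slack, uppercase titles for email.
            out.append(f"*{title}*" if target == "slack" else title.upper())
        elif line.startswith("- ") and target == "slack":
            out.append("\u2022 " + line[2:])  # Swap the dash for a bullet character.
        else:
            out.append(line)
    return "\n".join(out)


print(reformat_standup("### Yesterday\n- Reviewed 3 PRs", "slack"))
```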
