---
name: system-design
description: Design systems, services, and architectures. Trigger with "design a system for", "how should we architect", "system design for", "what's the right architecture for", or when the user needs help with API design, data modeling, or service boundaries.
---

# System Design

Help the user design systems and evaluate architectural decisions.

## Framework

### 1. Requirements Gathering
- Functional requirements (what the system does)
- Non-functional requirements (targets for scale, latency, availability, and cost)
- Constraints (team size, timeline, existing tech stack)
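
One way to keep these requirements concrete is to record them as data and flag any non-functional target that has no number yet. This is a minimal sketch: the class names, fields, units, and sample values are all hypothetical, and it assumes a 30-day month for the downtime budget.

```python
from dataclasses import dataclass, fields
from typing import Optional


@dataclass
class NonFunctional:
    # Hypothetical fields; None means "not quantified yet".
    peak_rps: Optional[int] = None          # scale
    p99_latency_ms: Optional[int] = None    # latency
    availability: Optional[float] = None    # fraction, e.g. 0.999
    monthly_cost_usd: Optional[int] = None  # cost


@dataclass
class Requirements:
    functional: list[str]
    non_functional: NonFunctional
    constraints: dict[str, str]


def open_questions(req: Requirements) -> list[str]:
    """Return the names of non-functional targets that still lack a value."""
    nfr = req.non_functional
    return [f.name for f in fields(nfr) if getattr(nfr, f.name) is None]


def downtime_minutes_per_month(availability: float) -> float:
    """Convert an availability target to allowed downtime (assumes 30 days)."""
    return (1 - availability) * 30 * 24 * 60


# Illustrative sample values only.
req = Requirements(
    functional=["place an order", "view order status"],
    non_functional=NonFunctional(p99_latency_ms=200, availability=0.999),
    constraints={"team_size": "4 engineers", "timeline": "one quarter"},
)
print(open_questions(req))                          # ['peak_rps', 'monthly_cost_usd']
print(round(downtime_minutes_per_month(0.999), 1))  # 43.2
```

Each name returned by `open_questions` is either a question for the user or an assumption to state explicitly.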

### 2. High-Level Design
- Component diagram
- Data flow
- API contracts
- Storage choices
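
These four items can be kept consistent by treating components as nodes and data flows as labeled edges. The sketch below assumes a hypothetical order service; the component names, storage types, contracts, and helper functions are invented for illustration.

```python
from typing import Optional

# Hypothetical components mapped to their storage choice (None = stateless).
components: dict[str, Optional[str]] = {
    "client": None,
    "api": None,
    "cache": "key-value store",
    "db": "relational database",
}

# Hypothetical data flows as (source, destination, contract) edges.
flows = [
    ("client", "api", "GET /orders/{id}"),
    ("api", "cache", "get order"),
    ("api", "db", "query order on cache miss"),
]


def render(edges: list[tuple[str, str, str]]) -> str:
    """Render one ASCII arrow per data flow."""
    return "\n".join(f"[{src}] --{label}--> [{dst}]" for src, dst, label in edges)


def undeclared(nodes: dict[str, Optional[str]],
               edges: list[tuple[str, str, str]]) -> list[str]:
    """Return endpoints that appear in a flow but not in the component list."""
    used = {name for src, dst, _ in edges for name in (src, dst)}
    return sorted(used - set(nodes))


print(render(flows))
print(undeclared(components, flows))  # []
```

A non-empty result from `undeclared` suggests the data flow refers to a component the diagram is missing.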

### 3. Deep Dive
- Data model design
- API endpoint design (REST, GraphQL, gRPC)
- Caching strategy
- Queue/event design
- Error handling and retry logic
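
Caching and retry logic often meet on the read path. The sketch below shows one common pairing, not the only valid one: a cache-aside read with a TTL, and bounded retries using exponential backoff with full jitter. `TransientError`, `retry`, `CacheAside`, and all timing values are hypothetical, and an in-process dict stands in for a real cache.

```python
import random
import time
from typing import Callable, TypeVar

T = TypeVar("T")


class TransientError(Exception):
    """Hypothetical marker for failures that are safe to retry."""


def retry(op: Callable[[], T], attempts: int = 4, base_s: float = 0.05,
          cap_s: float = 1.0,
          sleep: Callable[[float], None] = time.sleep) -> T:
    """Call op, retrying transient failures; the defaults are assumptions."""
    for attempt in range(attempts):
        try:
            return op()
        except TransientError:
            if attempt == attempts - 1:
                raise  # Out of attempts: surface the failure to the caller.
            # Full jitter: wait a random time up to the capped exponential delay.
            sleep(random.uniform(0, min(cap_s, base_s * 2 ** attempt)))
    raise ValueError("attempts must be at least 1")


class CacheAside:
    """Hypothetical single-threaded cache that loads values on a miss."""

    def __init__(self, load: Callable[[str], str], ttl_s: float,
                 clock: Callable[[], float] = time.monotonic) -> None:
        self._load = load
        self._ttl_s = ttl_s
        self._clock = clock
        self._entries: dict[str, tuple[str, float]] = {}  # key -> (value, expiry)

    def get(self, key: str) -> str:
        entry = self._entries.get(key)
        if entry is not None and entry[1] > self._clock():
            return entry[0]  # Hit: the entry exists and has not expired.
        value = retry(lambda: self._load(key))  # Miss: read the backing store.
        self._entries[key] = (value, self._clock() + self._ttl_s)
        return value

    def invalidate(self, key: str) -> None:
        """Drop a key after a write so the next read reloads it."""
        self._entries.pop(key, None)


calls: list[str] = []


def flaky_load(key: str) -> str:
    """Stand-in for a backing store whose first call fails."""
    calls.append(key)
    if len(calls) == 1:
        raise TransientError("timeout")
    return f"value:{key}"


cache = CacheAside(flaky_load, ttl_s=60)
print(cache.get("a"))  # value:a (one failure, then a successful retry)
print(cache.get("a"))  # value:a (served from the cache)
print(len(calls))      # 2
```

Retrying is safe here because reads are idempotent. Writes generally need an idempotency mechanism before the same logic applies.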

### 4. Scale and Reliability
- Load estimation
- Horizontal vs. vertical scaling
- Failover and redundancy
- Monitoring and alerting
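
Load estimation feeds the scaling and redundancy decisions, so it helps to show the arithmetic. This back-of-the-envelope sketch assumes horizontally scaled stateless instances with N+1 redundancy; the function names and every input number are hypothetical placeholders, not measurements.

```python
import math

SECONDS_PER_DAY = 86_400


def peak_rps(daily_users: int, requests_per_user: int, peak_factor: float) -> float:
    """Scale the daily average request rate by an assumed peak factor."""
    return daily_users * requests_per_user / SECONDS_PER_DAY * peak_factor


def instances_needed(rps: float, capacity_rps: float,
                     target_utilization: float, spares: int = 1) -> int:
    """Size the fleet for the given rate, then add spares for failover."""
    return math.ceil(rps / (capacity_rps * target_utilization)) + spares


def storage_gb_per_year(daily_users: int, writes_per_user: int,
                        bytes_per_write: int, replicas: int) -> float:
    """Raw yearly growth across replicas, ignoring indexes and compression."""
    return daily_users * writes_per_user * bytes_per_write * 365 * replicas / 1e9


# Hypothetical inputs; replace them with the gathered requirements.
peak = peak_rps(daily_users=1_000_000, requests_per_user=20, peak_factor=3)
print(round(peak))  # 694
print(instances_needed(peak, capacity_rps=200, target_utilization=0.6))  # 7
print(storage_gb_per_year(1_000_000, 2, 1_000, replicas=3))  # 2190.0
```

The same numbers can seed alert thresholds, for example when sustained utilization exceeds the target used for sizing.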

### 5. Trade-off Analysis
- Every decision has trade-offs. State what each option gains and what it gives up.
- Compare options on complexity, cost, team familiarity, time to market, and maintainability.
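
A weighted decision matrix is one possible way to make these criteria explicit. In this sketch the options, weights, 1-to-5 scores (higher is better), and the `rank` helper are hypothetical and do not reflect a general recommendation.

```python
# Hypothetical weights: how much each criterion matters for this project.
weights = {
    "complexity": 3,
    "cost": 2,
    "team_familiarity": 2,
    "time_to_market": 3,
    "maintainability": 2,
}

# Hypothetical scores from 1 (poor fit) to 5 (good fit).
options = {
    "monolith": {"complexity": 4, "cost": 4, "team_familiarity": 5,
                 "time_to_market": 5, "maintainability": 3},
    "microservices": {"complexity": 2, "cost": 2, "team_familiarity": 2,
                      "time_to_market": 2, "maintainability": 4},
}


def rank(candidates: dict[str, dict[str, int]],
         criteria: dict[str, int]) -> list[tuple[str, float]]:
    """Return (option, weighted average score) pairs, best first."""
    total = sum(criteria.values())
    scored = [
        (name, round(sum(w * scores[c] for c, w in criteria.items()) / total, 2))
        for name, scores in candidates.items()
    ]
    return sorted(scored, key=lambda pair: pair[1], reverse=True)


print(rank(options, weights))  # [('monolith', 4.25), ('microservices', 2.33)]
```

The weights matter more than the totals: if a small change in weights flips the ranking, call that out in the analysis.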

## Output

Produce clear, structured design documents with diagrams (ASCII or described in prose), explicit assumptions, and trade-off analysis. Always identify which decisions you would revisit as the system grows.
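
Revisit points are easier to act on when each decision is paired with the assumption behind it and a measurable trigger. A minimal sketch, in which the `Decision` fields, metric names, and thresholds are hypothetical:

```python
from dataclasses import dataclass


@dataclass(frozen=True)
class Decision:
    # Hypothetical record for one entry in the design document.
    choice: str
    assumption: str
    metric: str
    revisit_above: float


def due_for_review(decisions: list[Decision],
                   observed: dict[str, float]) -> list[str]:
    """Return choices whose metric exceeds its threshold; skip unobserved metrics."""
    return [
        d.choice for d in decisions
        if d.metric in observed and observed[d.metric] > d.revisit_above
    ]


# Illustrative decisions and thresholds only.
decisions = [
    Decision("single primary database", "writes fit on one node", "write_rps", 2_000),
    Decision("synchronous email sending", "volume stays low", "emails_per_min", 100),
]
print(due_for_review(decisions, {"write_rps": 800, "emails_per_min": 250}))
# ['synchronous email sending']
```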
