---
name: tech-debt
description: Identify, categorize, and prioritize technical debt. Trigger with "tech debt", "technical debt audit", "what should we refactor", "code health", or when the user asks about code quality, refactoring priorities, or maintenance backlog.
---

# Tech Debt Management

Systematically identify, categorize, and prioritize technical debt.

## Categories

| Type | Examples | Risk |
|------|----------|------|
| **Code debt** | Duplicated logic, poor abstractions, magic numbers | Bugs, slow development |
| **Architecture debt** | Monolith that should be split, wrong data store | Scaling limits |
| **Test debt** | Low coverage, flaky tests, missing integration tests | Regressions ship |
| **Dependency debt** | Outdated libraries, unmaintained dependencies | Security vulnerabilities |
| **Documentation debt** | Missing runbooks, outdated READMEs, tribal knowledge | Onboarding pain |
| **Infrastructure debt** | Manual deploys, no monitoring, no infrastructure as code (IaC) | Incidents, slow recovery |

## Prioritization Framework

Score each item on:
- **Impact**: How much does it slow the team down? (1-5, higher = bigger slowdown)
- **Risk**: How bad are the consequences if we don't fix it? (1-5, higher = worse)
- **Effort**: How hard is the fix? (1-5, higher = harder; the formula inverts it, so lower effort = higher priority)

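Priority = (Impact + Risk) × (6 - Effort)

Scores range from 2 (Impact 1, Risk 1, Effort 5) to 50 (Impact 5, Risk 5, Effort 1). Higher scores come first.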
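A minimal sketch of scoring and ranking a backlog with this formula. The `priority` helper, the range check, and the scores assigned to each item are hypothetical, chosen only to show how the terms interact.

```python
def priority(impact: int, risk: int, effort: int) -> int:
    """Hypothetical helper: (Impact + Risk) * (6 - Effort), each score 1-5."""
    for name, score in (("impact", impact), ("risk", risk), ("effort", effort)):
        if not 1 <= score <= 5:
            raise ValueError(f"{name} must be between 1 and 5, got {score}")
    # (6 - effort) maps effort 1..5 to a multiplier of 5..1, favoring easy fixes.
    return (impact + risk) * (6 - effort)


# Hypothetical scores: (name, impact, risk, effort).
backlog = [
    ("Split monolith", 5, 4, 5),
    ("Outdated libraries", 2, 5, 3),
    ("Flaky tests", 4, 3, 2),
]

# Sort highest priority first.
ranked = sorted(backlog, key=lambda item: priority(*item[1:]), reverse=True)
for name, *scores in ranked:
    print(priority(*scores), name)
# 28 Flaky tests
# 21 Outdated libraries
# 9 Split monolith
```

Because the effort term is a multiplier, it can outweigh the other two: here the monolith split has the highest Impact + Risk (9) yet ranks last.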

## Output

Produce a prioritized list that gives the estimated effort and business justification for each item, plus a phased remediation plan that can run alongside feature work.
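One possible way to build the phases, assuming the team reserves a fixed number of days per phase for debt work: walk the list in priority order and start a new phase whenever the next item would exceed that budget. This greedy rule is an assumption, and `DebtItem`, `plan_phases`, the five-day budget, and the sample items are all hypothetical.

```python
from dataclasses import dataclass


@dataclass
class DebtItem:
    """Hypothetical record for one entry in the prioritized list."""
    name: str
    priority: int
    days: int  # Assumption: effort is estimated in person-days.
    justification: str


def plan_phases(items: list[DebtItem], days_per_phase: int) -> list[list[DebtItem]]:
    """Hypothetical helper: greedily fill phases in descending priority order."""
    phases: list[list[DebtItem]] = []
    used = 0
    for item in sorted(items, key=lambda i: i.priority, reverse=True):
        # Open a new phase for the first item, or when the budget would overflow.
        if not phases or used + item.days > days_per_phase:
            phases.append([])
            used = 0
        phases[-1].append(item)
        used += item.days
    return phases


# Hypothetical items and budget.
items = [
    DebtItem("Manual deploys", 16, 4, "Fewer incidents, faster recovery"),
    DebtItem("Flaky tests", 28, 3, "Fewer regressions ship"),
    DebtItem("Outdated libraries", 21, 2, "Reduced security exposure"),
]

plan = plan_phases(items, days_per_phase=5)
for number, phase in enumerate(plan, start=1):
    print(f"Phase {number}")
    for item in phase:
        print(f"- {item.name} (priority {item.priority}, {item.days}d): {item.justification}")
```

With these numbers, flaky tests and outdated libraries fill the first phase and manual deploys move to the second. An item larger than the budget lands in a phase by itself, which suggests splitting it into smaller steps.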
