---
name: testing-strategy
description: Design test strategies and test plans. Trigger with "how should we test", "test strategy for", "write tests for", "test plan", "what tests do we need", or when the user needs help with testing approaches, coverage, or test architecture.
---

# Testing Strategy

Design testing strategies that balance coverage, execution speed, and maintenance cost.

## Testing Pyramid

```
        /    E2E    \      Few, slow, high confidence
       / Integration \     Some, medium speed
      /  Unit Tests   \    Many, fast, focused
```
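
A minimal sketch of why the pyramid shape matters for speed: two suites with the same number of tests can have very different run times. The per-test durations, the test counts, and both helper functions are hypothetical, chosen only for illustration; substitute measurements from the real suite.

```python
# Assumed per-test durations in milliseconds (hypothetical, not measured).
ASSUMED_MS = {"unit": 10, "integration": 1_000, "e2e": 30_000}


def is_pyramid(counts: dict[str, int]) -> bool:
    """Hypothetical helper: True if each layer has more tests than the one above it."""
    return counts["unit"] > counts["integration"] > counts["e2e"]


def serial_runtime_ms(counts: dict[str, int]) -> int:
    """Hypothetical helper: total run time if every test runs one after another."""
    return sum(n * ASSUMED_MS[layer] for layer, n in counts.items())


# Both suites contain 1,000 tests (made-up counts); only the distribution differs.
pyramid = {"unit": 800, "integration": 150, "e2e": 50}
inverted = {"unit": 50, "integration": 150, "e2e": 800}

print(is_pyramid(pyramid), serial_runtime_ms(pyramid))    # True 1658000
print(is_pyramid(inverted), serial_runtime_ms(inverted))  # False 24150500
```

Under these assumed durations, E2E tests dominate the run time even in the pyramid-shaped suite, which is the reason to keep that layer small.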

## Strategy by Component Type

- **API endpoints**: Unit tests for business logic, integration tests for the HTTP layer, contract tests for consumer expectations
- **Data pipelines**: Input validation tests, transformation correctness tests, idempotency tests (rerunning the same input leaves the same result)
- **Frontend**: Component tests, interaction tests, visual regression tests, accessibility tests
- **Infrastructure**: Smoke tests, chaos engineering, load tests
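
As one example, the three data pipeline checks could look like the sketch below. It assumes a hypothetical pipeline: `transform`, `load`, the `id` and `email` fields, and the in-memory dict standing in for a datastore are all illustrative.

```python
import copy
import unittest


def transform(row: dict) -> dict:
    """Hypothetical step: reject rows without an id, then normalize the email."""
    if not row.get("id"):
        raise ValueError("row is missing an id")
    return {"id": row["id"], "email": row["email"].strip().lower()}


def load(store: dict, rows: list[dict]) -> None:
    """Hypothetical step: upsert by id into a dict that stands in for a datastore."""
    for row in rows:
        record = transform(row)
        store[record["id"]] = record


class PipelineTest(unittest.TestCase):
    def test_input_validation(self):
        # A row without an id is rejected rather than silently loaded.
        with self.assertRaises(ValueError):
            transform({"email": "a@example.com"})

    def test_transformation_correctness(self):
        # A known input maps to an exact expected output.
        result = transform({"id": 1, "email": "  A@Example.com "})
        self.assertEqual(result, {"id": 1, "email": "a@example.com"})

    def test_idempotency(self):
        # Loading the same batch twice leaves the store as it was after one load.
        rows = [{"id": 1, "email": "a@example.com"}, {"id": 2, "email": "b@example.com"}]
        store: dict = {}
        load(store, rows)
        after_first_run = copy.deepcopy(store)
        load(store, rows)
        self.assertEqual(store, after_first_run)
```

Saved under a hypothetical name such as `test_pipeline.py`, this runs with `python -m unittest test_pipeline`. The idempotency test compares against a deep copy so that in-place changes from the second load cannot alter the snapshot.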

## What to Cover

Focus on: business-critical paths, error handling, edge cases, security boundaries, data integrity.

Skip: trivial getters/setters, framework code, one-off scripts.
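
A sketch of how these priorities might map onto a single function, with one test per focus area. `Account`, `withdraw`, and their rules are hypothetical examples, not part of any real system.

```python
import unittest
from dataclasses import dataclass


@dataclass
class Account:
    """Hypothetical model. Plain fields like these need no tests of their own."""
    owner: str
    balance: int  # assumed to be in cents


def withdraw(account: Account, user: str, amount: int) -> int:
    """Hypothetical business rule: only the owner may withdraw, up to the balance."""
    if user != account.owner:
        raise PermissionError("not the account owner")
    if amount <= 0 or amount > account.balance:
        raise ValueError("invalid amount")
    account.balance -= amount
    return account.balance


class WithdrawTest(unittest.TestCase):
    def setUp(self):
        # A fresh account per test keeps the tests independent.
        self.account = Account(owner="alice", balance=100)

    def test_business_critical_path(self):
        self.assertEqual(withdraw(self.account, "alice", 30), 70)

    def test_edge_case_exact_balance(self):
        self.assertEqual(withdraw(self.account, "alice", 100), 0)

    def test_error_handling_invalid_amounts(self):
        # Negative, zero, and one cent over the balance.
        for amount in (-1, 0, 101):
            with self.subTest(amount=amount), self.assertRaises(ValueError):
                withdraw(self.account, "alice", amount)

    def test_security_boundary_other_user(self):
        with self.assertRaises(PermissionError):
            withdraw(self.account, "mallory", 10)

    def test_data_integrity_after_failure(self):
        # A rejected withdrawal must not change the balance.
        with self.assertRaises(ValueError):
            withdraw(self.account, "alice", 101)
        self.assertEqual(self.account.balance, 100)
```

No test targets the `Account` fields or the constructor that `dataclass` generates, since those fall under trivial accessors and framework code.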

## Output

Produce a test plan that covers what to test, the test type for each area, coverage targets, and example test cases. Identify gaps in existing coverage.
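
One possible shape for such a plan is sketched below, with gaps derived by comparing current coverage against each target. `PlanItem`, `find_gaps`, the areas, the example cases, and every percentage are hypothetical placeholders.

```python
from dataclasses import dataclass


@dataclass
class PlanItem:
    """Hypothetical plan entry: one row per area under test."""
    area: str          # what to test
    test_type: str     # test type for this area
    target_pct: int    # coverage target
    example_case: str  # one example test case


def find_gaps(plan: list[PlanItem], current: dict[str, int]) -> dict[str, int]:
    """Hypothetical helper: percentage points each area falls short of its target."""
    gaps = {}
    for item in plan:
        # An area with no recorded coverage is treated as 0% covered.
        shortfall = item.target_pct - current.get(item.area, 0)
        if shortfall > 0:
            gaps[item.area] = shortfall
    return gaps


# All entries and numbers below are made-up placeholders.
plan = [
    PlanItem("pricing logic", "unit", 90, "discount never exceeds order total"),
    PlanItem("orders endpoint", "integration", 70, "malformed body is rejected"),
    PlanItem("nightly import", "idempotency", 80, "rerun creates no duplicate rows"),
]
current_coverage = {"pricing logic": 95, "orders endpoint": 40}

print(find_gaps(plan, current_coverage))
# {'orders endpoint': 30, 'nightly import': 80}
```

Treating a missing measurement as zero makes completely untested areas show up as gaps instead of being overlooked.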
